# Connectors

## How tool references work

Plugin files use `~~category` as a placeholder for whatever tool the user connects in that category. For example, `~~cloud storage` might mean Box, Egnyte, or any other storage provider with an MCP server.
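
One way to picture the convention is as a lookup from category to connected tool. This is a minimal sketch; the `resolve_placeholders` helper, the `connected` mapping, and the sample sentence are hypothetical and not part of the plugin.

```python
import re


def resolve_placeholders(text: str, connected: dict[str, str]) -> str:
    """Hypothetical helper: replace each ~~category with the connected tool."""
    if not connected:
        return text
    # Category names can contain spaces, so match only known names,
    # trying the longest first.
    names = sorted(connected, key=len, reverse=True)
    pattern = re.compile("~~(" + "|".join(map(re.escape, names)) + r")(?!\w)")
    # Placeholders for categories with no connected tool are left unchanged.
    return pattern.sub(lambda match: connected[match.group(1)], text)


# Assumption: this user has connected Box but no chat tool.
step = "Save the contract to ~~cloud storage and post the link in ~~chat."
print(resolve_placeholders(step, {"cloud storage": "Box"}))
# Save the contract to Box and post the link in ~~chat.
```

Leaving `~~chat` intact makes the missing connection easy to spot.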

Plugins are **tool-agnostic**: they describe workflows in terms of categories (cloud storage, chat, office suite, etc.) rather than specific products. The `.mcp.json` file pre-configures specific MCP servers, but any other MCP server in the same category also works.
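
To show what "same category" means in practice, this sketch groups configured servers by the category they fill. It assumes the config lists servers under a top-level `mcpServers` key; the server names, the empty server settings, the `SERVER_CATEGORY` mapping, and the `servers_by_category` helper are all hypothetical.

```python
import json
from collections import defaultdict

# Assumption: servers sit under "mcpServers". Settings are omitted here.
MCP_JSON = '{"mcpServers": {"box": {}, "dropbox": {}, "slack": {}}}'

# Hypothetical mapping from server name to the category it fills.
SERVER_CATEGORY = {
    "box": "cloud storage",
    "egnyte": "cloud storage",
    "dropbox": "cloud storage",
    "slack": "chat",
}


def servers_by_category(config_text: str) -> dict[str, list[str]]:
    """Hypothetical helper: group configured server names by category."""
    grouped = defaultdict(list)
    for name in json.loads(config_text).get("mcpServers", {}):
        # Servers missing from the mapping are collected rather than dropped.
        grouped[SERVER_CATEGORY.get(name, "uncategorized")].append(name)
    return dict(grouped)


print(servers_by_category(MCP_JSON))
# {'cloud storage': ['box', 'dropbox'], 'chat': ['slack']}
```

A workflow that refers to `~~cloud storage` depends only on that category being filled, so swapping `box` for `dropbox` would not change the plugin files.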

## Connectors for this plugin

| Category | Placeholder | Included servers | Other options |
|----------|-------------|-----------------|---------------|
| Calendar | `~~calendar` | Google Calendar | Microsoft 365 |
| Chat | `~~chat` | Slack | Microsoft Teams |
| Cloud storage | `~~cloud storage` | Box, Egnyte | Dropbox, SharePoint, Google Drive |
| CLM | `~~CLM` | — | Ironclad, Agiloft |
| CRM | `~~CRM` | — | Salesforce, HubSpot |
| Email | `~~email` | Gmail | Microsoft 365 |
| E-signature | `~~e-signature` | DocuSign | Adobe Sign |
| Office suite | `~~office suite` | Microsoft 365 | Google Workspace |
| Project tracker | `~~project tracker` | Atlassian (Jira/Confluence) | Linear, Asana |
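
The table can also be read as data, which answers two setup questions: which categories ship with no server, and which categories a single product can fill. This is a minimal sketch; the values come from the table, while the `CONNECTORS` structure and both helper functions are hypothetical.

```python
# Hypothetical structure: placeholder name -> (included servers, other options).
CONNECTORS = {
    "calendar": (["Google Calendar"], ["Microsoft 365"]),
    "chat": (["Slack"], ["Microsoft Teams"]),
    "cloud storage": (["Box", "Egnyte"], ["Dropbox", "SharePoint", "Google Drive"]),
    "CLM": ([], ["Ironclad", "Agiloft"]),
    "CRM": ([], ["Salesforce", "HubSpot"]),
    "email": (["Gmail"], ["Microsoft 365"]),
    "e-signature": (["DocuSign"], ["Adobe Sign"]),
    "office suite": (["Microsoft 365"], ["Google Workspace"]),
    "project tracker": (["Atlassian (Jira/Confluence)"], ["Linear", "Asana"]),
}


def without_included_server() -> list[str]:
    """Hypothetical helper: categories whose included-server list is empty."""
    return [name for name, (included, _) in CONNECTORS.items() if not included]


def categories_for(product: str) -> list[str]:
    """Hypothetical helper: categories listing the product in either column."""
    return [
        name
        for name, (included, others) in CONNECTORS.items()
        if product in included + others
    ]


print(without_included_server())        # ['CLM', 'CRM']
print(categories_for("Microsoft 365"))  # ['calendar', 'email', 'office suite']
```

`~~CLM` and `~~CRM` have no included server, so workflows that use them need a server that you connect yourself.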
