# Legal Productivity Plugin

An AI-powered productivity plugin for in-house legal teams. It is designed primarily for [Cowork](https://claude.com/product/cowork), Anthropic's agentic desktop application, and also works in Claude Code. The plugin automates contract review, NDA triage, compliance workflows, legal briefings, and templated responses, all configurable to your organization's playbook and risk tolerances.

> **Disclaimer:** This plugin assists with legal workflows but does not provide legal advice. Always verify conclusions with qualified legal professionals. AI-generated analysis should be reviewed by licensed attorneys before being relied upon for legal decisions. The default playbook examples in this plugin reflect U.S. legal positions and jurisdictions (Delaware, New York, California). If you operate under a different legal system (EU, UK, Netherlands, Australia, etc.), you must customize the playbook in `legal.local.md` (`.claude/legal.local.md` in Claude Code) to reflect your jurisdiction's legal requirements, standard contract terms, and compliance obligations before relying on the plugin's analysis.

## Target Personas

- **Commercial Counsel** -- Contract negotiation, vendor management, deal support
- **Product Counsel** -- Product reviews, terms of service, privacy policies, IP matters
- **Privacy / Compliance** -- Data protection regulations, DPA reviews, data subject requests, regulatory monitoring
- **Litigation Support** -- Discovery holds, document review prep, case briefings

## Quick Start

### 1. Install the plugin

```
claude plugin marketplace add anthropics/knowledge-work-plugins
claude plugin install legal@knowledge-work-plugins
```

### 2. Configure your playbook

Create a local settings file named `legal.local.md` to encode your team's negotiation playbook, risk tolerances, and standard terms. Save it where Claude can find it:

- **Cowork**: Any folder you've shared with Cowork (via the folder picker). The plugin finds it automatically.
- **Claude Code**: Your project's `.claude/` directory.

Use this example playbook as a starting point and replace the positions with your own:

```markdown
# Legal Playbook Configuration

## Contract Review Positions

### Limitation of Liability
- Standard position: Mutual cap at 12 months of fees paid/payable
- Acceptable range: 6-24 months of fees
- Escalation trigger: Uncapped liability, consequential damages inclusion

### Indemnification
- Standard position: Mutual indemnification for IP infringement and data breach
- Acceptable: Indemnification limited to third-party claims only
- Escalation trigger: Unilateral indemnification obligations, uncapped indemnification

### IP Ownership
- Standard position: Each party retains pre-existing IP; customer owns customer data
- Escalation trigger: Broad IP assignment clauses, work-for-hire provisions for pre-existing IP

### Data Protection
- Standard position: Require DPA for any personal data processing
- Requirements: Sub-processor notification, data deletion on termination, breach notification within 72 hours
- Escalation trigger: No DPA offered, cross-border transfer without safeguards

### Term and Termination
- Standard position: Annual term with 30-day termination for convenience
- Acceptable: Multi-year with termination for convenience after initial term
- Escalation trigger: Auto-renewal without notice period, no termination for convenience

### Governing Law
- Preferred: [Your jurisdiction]
- Acceptable: Major commercial jurisdictions (NY, DE, CA, England & Wales)
- Escalation trigger: Non-standard jurisdictions, mandatory arbitration in unfavorable venue

## NDA Defaults
- Mutual obligations required
- Term: 2-3 years standard, 5 years for trade secrets
- Standard carveouts: independently developed, publicly available, rightfully received from third party
- Residuals clause: acceptable if narrowly scoped

## Response Templates
Configure paths to your template files or define inline templates for common inquiries.
```
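
A playbook is easy to leave half-finished, so a quick check before first use can help. The sketch below is not part of the plugin: `lint_playbook` is a hypothetical helper, and it assumes your file follows the layout of the example above (one `###` heading per clause, an `Escalation trigger:` bullet, and placeholders in square brackets).

```python
import re


def lint_playbook(text: str) -> list[str]:
    """Hypothetical helper: list gaps in a playbook laid out like the example."""
    problems = []
    # Splitting on a capture group yields [preamble, heading, body, heading, body, ...].
    parts = re.split(r"^### (.+)$", text, flags=re.MULTILINE)
    for heading, body in zip(parts[1::2], parts[2::2]):
        # A clause ends where the next "## " section begins.
        body = re.split(r"^## ", body, maxsplit=1, flags=re.MULTILINE)[0]
        # Assumption: every clause should define an escalation trigger.
        if "- Escalation trigger:" not in body:
            problems.append(f"{heading}: no escalation trigger")
        # Bracketed text not followed by "(" is treated as a placeholder, not a link.
        for placeholder in re.findall(r"\[[^\]]+\](?!\()", body):
            problems.append(f"{heading}: unfilled placeholder {placeholder}")
    return problems


sample = """## Contract Review Positions

### IP Ownership
- Standard position: Each party retains pre-existing IP

### Governing Law
- Preferred: [Your jurisdiction]
- Escalation trigger: Non-standard jurisdictions
"""

for problem in lint_playbook(sample):
    print(problem)
# IP Ownership: no escalation trigger
# Governing Law: unfilled placeholder [Your jurisdiction]
```

To check your own file, pass its contents to `lint_playbook` in place of `sample`.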

### 3. Connect your tools

The plugin works best when connected to your existing tools via MCP (Model Context Protocol). Pre-configured servers include Slack, Box, Egnyte, Atlassian, and Microsoft 365. See [CONNECTORS.md](CONNECTORS.md) for the full list of supported categories and options.

## Commands

### `/review-contract` -- Contract Review Against Playbook

Review a contract against your organization's negotiation playbook. The command flags deviations, generates redlines, and analyzes the business impact.

```
/review-contract
```

Accepts a file upload, a URL, or pasted contract text. Asks for context (your side of the deal, deadline, focus areas), then reviews the contract clause by clause against your configured playbook.

### `/triage-nda` -- NDA Pre-Screening

Triage incoming NDAs against standard criteria. Each NDA is categorized as GREEN (standard approval), YELLOW (counsel review), or RED (significant issues).

```
/triage-nda
```
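
To make the three categories concrete, here is a minimal sketch of how a few of the NDA defaults from the example playbook could map to them. It is an illustration, not the plugin's logic: the `Nda` fields and `triage` function are hypothetical, the choice of which gaps count as RED or YELLOW is an assumption, and the trade-secret term and residuals clause are left out.

```python
from dataclasses import dataclass

# Carveouts listed under "NDA Defaults" in the example playbook.
STANDARD_CARVEOUTS = {
    "independently developed",
    "publicly available",
    "rightfully received from third party",
}


@dataclass
class Nda:
    """Hypothetical summary of the terms found in an NDA."""
    mutual: bool
    term_years: int
    carveouts: set[str]


def triage(nda: Nda) -> tuple[str, list[str]]:
    """Return the most severe category triggered and the issues behind it."""
    red, yellow = [], []
    # Assumption: one-way obligations are a significant issue.
    if not nda.mutual:
        red.append("obligations are not mutual")
    # Assumption: a non-standard term or a missing carveout needs counsel review.
    if not 2 <= nda.term_years <= 3:
        yellow.append(f"term of {nda.term_years} years is outside 2-3 years")
    for missing in sorted(STANDARD_CARVEOUTS - nda.carveouts):
        yellow.append(f"missing carveout: {missing}")
    if red:
        return "RED", red + yellow
    if yellow:
        return "YELLOW", yellow
    return "GREEN", []


print(triage(Nda(mutual=True, term_years=4, carveouts=set(STANDARD_CARVEOUTS))))
# ('YELLOW', ['term of 4 years is outside 2-3 years'])
```

The most severe issue sets the category, but every issue is reported so the reviewer sees the full list.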

### `/vendor-check` -- Vendor Agreement Status

Check the status of existing agreements with a vendor across your connected systems.

```
/vendor-check [vendor name]
```

Reports on existing NDAs, MSAs, DPAs, expiration dates, and key terms.

### `/brief` -- Legal Team Briefing

Generate contextual briefings for your legal work.

```
/brief daily          # Morning brief of legal-relevant items
/brief topic [query]  # Research brief on a specific legal question
/brief incident       # Rapid brief on a developing situation
```

### `/respond` -- Generate Templated Response

Generate a response from your configured templates for common inquiry types.

```
/respond [inquiry-type]
```

Supported inquiry types include data subject request, discovery hold, vendor question, NDA request, and any custom categories you define.

## Skills

| Skill | Description |
|-------|-------------|
| `contract-review` | Playbook-based contract analysis, deviation classification, redline generation |
| `nda-triage` | NDA screening criteria, classification rules, routing recommendations |
| `compliance` | Privacy regulations (GDPR, CCPA), DPA review, data subject requests |
| `canned-responses` | Template management, response categories, escalation triggers |
| `legal-risk-assessment` | Risk severity framework, classification levels, escalation criteria |
| `meeting-briefing` | Meeting prep methodology, context gathering, action item tracking |

## Example Workflows

### Contract Review

1. Receive a vendor contract via email
2. Run `/review-contract` and upload the document
3. Provide context: "We are the customer, need to close by end of quarter, focus on data protection and liability"
4. Receive clause-by-clause analysis with GREEN/YELLOW/RED flags
5. Get specific redline language for YELLOW and RED items
6. Share the analysis with your deal team

### NDA Triage

1. Sales team sends an NDA from a new prospect
2. Run `/triage-nda` and paste or upload the NDA
3. Get a classification: GREEN (route for signature), YELLOW (specific issues to review), or RED (needs full counsel review)
4. Approve GREEN NDAs directly; for YELLOW or RED NDAs, address the flagged issues first

### Daily Brief

1. Start your morning with `/brief daily`
2. Get a summary of overnight contract requests, compliance questions, upcoming deadlines, and calendar items needing legal prep
3. Prioritize your day based on urgency and deadlines

### Vendor Check

1. Business team asks about a new engagement with an existing vendor
2. Run `/vendor-check Acme Corp`
3. See existing agreements, expiration dates, and key terms at a glance
4. Decide whether you need a new NDA or can proceed under existing terms
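
The last step is partly a date comparison, sketched below. The `Agreement` record, the `needs_new_nda` function, and the sample dates are hypothetical, and the sketch assumes an NDA is usable only if it stays in force through the end of the engagement. It does not check whether the NDA's scope covers the new work.

```python
from dataclasses import dataclass
from datetime import date


@dataclass
class Agreement:
    """Hypothetical record of one agreement on file for a vendor."""
    kind: str  # e.g. "NDA", "MSA", "DPA"
    expires: date


def needs_new_nda(agreements: list[Agreement], needed_through: date) -> bool:
    """True if no NDA on file stays in force through the given date."""
    # Assumption: only the expiration date matters here; scope is reviewed separately.
    return not any(a.kind == "NDA" and a.expires >= needed_through for a in agreements)


# Made-up sample data for illustration.
on_file = [Agreement("NDA", date(2030, 6, 30)), Agreement("MSA", date(2031, 12, 31))]

print(needs_new_nda(on_file, date(2030, 3, 31)))  # False
print(needs_new_nda(on_file, date(2030, 9, 30)))  # True
```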

## MCP Integration

> If you see unfamiliar placeholders or need to check which tools are connected, see [CONNECTORS.md](CONNECTORS.md).

The plugin connects to your tools through MCP (Model Context Protocol) servers:

| Category | Examples | Purpose |
|----------|----------|---------|
| Chat | Slack, Teams | Team requests, notifications, triage |
| Cloud storage | Box, Egnyte | Playbooks, templates, precedents |
| Office suite | Microsoft 365 | Email, calendar, documents |
| Project tracker | Atlassian (Jira/Confluence) | Matter tracking, tasks |

See [CONNECTORS.md](CONNECTORS.md) for the full list of supported integrations, including contract lifecycle management (CLM), CRM, and e-signature tools.

Configure connections in `.mcp.json`. The plugin degrades gracefully when a tool is unavailable: it notes the gap and suggests manual checks.
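
If you want to see in advance which categories have no connection, a sketch like this one can compare `.mcp.json` against the table above. It assumes servers are listed under a top-level `mcpServers` key. The server names and `missing_categories` are hypothetical, so match them to the keys in your own file.

```python
import json

# Assumption: these server names are placeholders; use the keys from your .mcp.json.
CATEGORY_SERVERS = {
    "Chat": {"slack", "teams"},
    "Cloud storage": {"box", "egnyte"},
    "Office suite": {"microsoft-365"},
    "Project tracker": {"atlassian"},
}


def missing_categories(mcp_json: str) -> list[str]:
    """Return the categories that have no configured server."""
    configured = set(json.loads(mcp_json).get("mcpServers", {}))
    return [name for name, servers in CATEGORY_SERVERS.items() if not servers & configured]


# Connection settings are left empty because only the server names matter here.
sample_config = '{"mcpServers": {"slack": {}, "box": {}}}'

print(missing_categories(sample_config))
# ['Office suite', 'Project tracker']
```

This only shows what is configured, not whether each server is reachable or authenticated.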

## Customization

### Playbook Configuration

Your playbook is the heart of the contract review system. Define your positions in `legal.local.md`:

- **Standard positions**: Your preferred contract terms
- **Acceptable ranges**: What you can agree to without escalation
- **Escalation triggers**: Terms that require senior review or outside counsel
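
As a rough illustration of how the three tiers interact, the sketch below applies the Limitation of Liability positions from the example playbook (12 months standard, 6-24 months acceptable). The function is hypothetical and ignores whether the cap is mutual.

```python
from typing import Optional


def classify_liability(cap_months: Optional[int], consequential_damages: bool) -> str:
    """Hypothetical classifier; cap_months=None means liability is uncapped."""
    # Escalation triggers are checked first so they override everything else.
    if cap_months is None or consequential_damages:
        return "ESCALATE"
    # Standard position.
    if cap_months == 12:
        return "STANDARD"
    # Acceptable range.
    if 6 <= cap_months <= 24:
        return "ACCEPTABLE"
    # A cap outside the acceptable range can't be agreed to without escalation.
    return "ESCALATE"


print(classify_liability(12, False))    # STANDARD
print(classify_liability(18, False))    # ACCEPTABLE
print(classify_liability(12, True))     # ESCALATE
print(classify_liability(None, False))  # ESCALATE
```

Writing positions with explicit bounds like these leaves less room for interpretation than terms such as "reasonable cap".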

### Response Templates

Define templates for common inquiries. Templates support variable substitution and include built-in escalation triggers for situations that should not use a templated response.
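
A minimal sketch of the idea, using Python's `string.Template` as a stand-in for the substitution step. The `$name` placeholder syntax, template wording, trigger keywords, and `respond` function are all assumptions for illustration; the plugin's own template format may differ.

```python
from string import Template

# Hypothetical template and placeholder syntax.
NDA_REQUEST = Template("Hi $requester, our standard mutual NDA for $counterparty is attached.")

# Assumption: simple keyword matching stands in for escalation triggers.
ESCALATION_KEYWORDS = ("litigation", "subpoena", "regulator")


def respond(inquiry: str, template: Template, **variables: str) -> str:
    """Fill the template unless the inquiry hits an escalation trigger."""
    hits = [word for word in ESCALATION_KEYWORDS if word in inquiry.lower()]
    if hits:
        return f"ESCALATE: matched {', '.join(hits)}"
    # substitute() raises KeyError if a variable is missing.
    return template.substitute(variables)


print(respond("Need an NDA for a new prospect", NDA_REQUEST,
              requester="Sam", counterparty="Acme Corp"))
# Hi Sam, our standard mutual NDA for Acme Corp is attached.
print(respond("NDA needed, possible litigation", NDA_REQUEST,
              requester="Sam", counterparty="Acme Corp"))
# ESCALATE: matched litigation
```

Failing on a missing variable is deliberate here: an error is safer than sending a response with an unfilled placeholder.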

### Risk Framework

Customize the risk assessment matrix to match your organization's risk appetite and classification scheme.
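
One common shape for such a matrix crosses severity with likelihood. The sketch below is a generic example: the 3x3 scale, the labels, the cell values, and `assess` are assumptions, not the framework shipped in the `legal-risk-assessment` skill.

```python
# Assumption: a 3x3 matrix keyed by severity, then likelihood.
RISK_MATRIX = {
    "minor":    {"unlikely": "LOW",    "possible": "LOW",    "likely": "MEDIUM"},
    "moderate": {"unlikely": "LOW",    "possible": "MEDIUM", "likely": "HIGH"},
    "severe":   {"unlikely": "MEDIUM", "possible": "HIGH",   "likely": "HIGH"},
}

# Assumption: only HIGH risks are escalated.
ESCALATE_AT = {"HIGH"}


def assess(severity: str, likelihood: str) -> tuple[str, bool]:
    """Return the risk level and whether it should be escalated."""
    level = RISK_MATRIX[severity][likelihood]
    return level, level in ESCALATE_AT


print(assess("moderate", "possible"))  # ('MEDIUM', False)
print(assess("severe", "possible"))    # ('HIGH', True)
```

A more risk-averse team might raise individual cells or escalate MEDIUM risks as well.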

## File Structure

```
legal/
├── .claude-plugin/plugin.json
├── .mcp.json
├── README.md
├── commands/
│   ├── review-contract.md
│   ├── triage-nda.md
│   ├── vendor-check.md
│   ├── brief.md
│   └── respond.md
└── skills/
    ├── contract-review/SKILL.md
    ├── nda-triage/SKILL.md
    ├── compliance/SKILL.md
    ├── canned-responses/SKILL.md
    ├── legal-risk-assessment/SKILL.md
    └── meeting-briefing/SKILL.md
```
